To get started, set your `ANTHROPIC_API_KEY` environment variable.
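
A minimal sketch of one way to do this, assuming a POSIX-compatible shell such as bash or zsh. The value `your-api-key-here` is a placeholder, not a real key:

```shell
# Placeholder value (assumption): replace it with your own API key
export ANTHROPIC_API_KEY="your-api-key-here"

# Confirm the variable is non-empty without printing the secret itself
if [ -n "$ANTHROPIC_API_KEY" ]; then
  echo "ANTHROPIC_API_KEY is set"
fi
```

`export` makes the variable visible to commands launched from the current shell session, so run `promptfoo` from the same terminal.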

Then run the evaluation from this directory:
```
promptfoo eval
```

Afterwards, you can view the results by running `promptfoo view`.
